
If neither `ANTHROPIC_API_KEY` nor `ANTHROPIC_AUTH_TOKEN` is set, `build` uses the first of the
following credentials that it finds:

1. The [profile](Self::profile) named by `ANTHROPIC_PROFILE`.
2. A [workload identity](crate::credentials::WorkloadIdentity), if `ANTHROPIC_FEDERATION_RULE_ID`,
   `ANTHROPIC_ORGANIZATION_ID` and either `ANTHROPIC_IDENTITY_TOKEN_FILE` or
   `ANTHROPIC_IDENTITY_TOKEN` are set. `ANTHROPIC_SERVICE_ACCOUNT_ID` and `ANTHROPIC_WORKSPACE_ID`
   are sent if set.
3. The [active profile](crate::credentials::profiles::ConfigDir::active_profile), where
   `ant auth login` saves your login by default (`ant` is Anthropic's command-line tool).
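
The order above can be modeled as a minimal sketch. Only the variable names come from this crate's
behavior: `Source`, `find_credential` and its parameters are hypothetical.

```rust
use std::collections::HashMap;

/// Hypothetical: the outcome of the search, for illustration only.
#[derive(Debug, PartialEq)]
enum Source {
    /// An API key or auth token is set, so no search takes place.
    SearchNotNeeded,
    NamedProfile(String),
    WorkloadIdentity,
    ActiveProfile(String),
    NotFound,
}

/// Hypothetical: `env` holds the environment variables that are set and `active_profile` is the
/// name of the active profile, if there is one.
fn find_credential(env: &HashMap<String, String>, active_profile: Option<&str>) -> Source {
    let is_set = |name: &str| env.contains_key(name);

    if is_set("ANTHROPIC_API_KEY") || is_set("ANTHROPIC_AUTH_TOKEN") {
        return Source::SearchNotNeeded;
    }
    // Step 1: an explicitly named profile takes precedence over the other two steps.
    if let Some(name) = env.get("ANTHROPIC_PROFILE") {
        return Source::NamedProfile(name.clone());
    }
    // Step 2: both IDs and at least one of the two identity token variables are required.
    if is_set("ANTHROPIC_FEDERATION_RULE_ID")
        && is_set("ANTHROPIC_ORGANIZATION_ID")
        && (is_set("ANTHROPIC_IDENTITY_TOKEN_FILE") || is_set("ANTHROPIC_IDENTITY_TOKEN"))
    {
        return Source::WorkloadIdentity;
    }
    // Step 3: fall back to the active profile, if any.
    match active_profile {
        Some(name) => Source::ActiveProfile(name.to_string()),
        None => Source::NotFound,
    }
}
```

In this model, an incomplete set of workload identity variables falls through to step 3.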

`build` reads profiles with blocking I/O. If the profile from step 1 cannot be used, `build` returns
[`ConfigError::Credentials`](crate::error::ConfigError::Credentials). Other problems, such as
missing variables for step 2 when there is no active profile, do not fail `build`. Instead, they
fail the requests that need a token.
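
A small sketch of when each kind of error surfaces, assuming credentials and errors are plain
strings. `SketchClient`, `SketchError`, `build_sketch` and `token` are hypothetical names, not part
of this crate.

```rust
/// Hypothetical stand-in for the error returned when the client is built.
#[derive(Debug, PartialEq)]
enum SketchError {
    Credentials(String),
}

/// Hypothetical client that keeps either a token or the reason it has none.
struct SketchClient {
    token: Result<String, String>,
}

impl SketchClient {
    /// Called by each request that needs a token. A deferred problem surfaces here.
    fn token(&self) -> Result<&str, &str> {
        self.token.as_deref().map_err(String::as_str)
    }
}

/// Hypothetical: `named_profile` is the result of loading the profile from step 1, or `None` if
/// no profile is named. `fallback` stands for steps 2 and 3 and only runs in the `None` case.
fn build_sketch(
    named_profile: Option<Result<String, String>>,
    fallback: impl FnOnce() -> Result<String, String>,
) -> Result<SketchClient, SketchError> {
    let token = match named_profile {
        // An unusable named profile fails immediately.
        Some(loaded) => Ok(loaded.map_err(SketchError::Credentials)?),
        // Any other problem is stored and reported later by `token`.
        None => fallback(),
    };
    Ok(SketchClient { token })
}
```

A successful `build` therefore does not guarantee that a usable credential was found.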

This search is skipped if a credential is set on the builder. It is also skipped if
`authorization`, `api-key` or `x-api-key` is set with [`default_header`](Self::default_header) or
in `ANTHROPIC_CUSTOM_HEADERS`. When the search is skipped, no profile's base URL is used either.
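
These conditions can be sketched as a single check. `skips_search` and its parameters are
hypothetical. The sketch assumes that the header names from both places have already been collected
into one list, and that they are compared case-insensitively, as is usual for HTTP header names.

```rust
/// Header names that cause the search to be skipped.
const CREDENTIAL_HEADERS: [&str; 3] = ["authorization", "api-key", "x-api-key"];

/// Hypothetical: `header_names` holds the names from `default_header` and from
/// `ANTHROPIC_CUSTOM_HEADERS`, already parsed by the caller.
fn skips_search(builder_has_credential: bool, header_names: &[&str]) -> bool {
    builder_has_credential
        || header_names.iter().any(|name| {
            // Assumption: names are matched without regard to ASCII case.
            CREDENTIAL_HEADERS
                .iter()
                .any(|known| name.eq_ignore_ascii_case(known))
        })
}
```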
